# commerce-common (package `commerce_common`)

The mechanisms both agent roles build on. The role packages (`shopping_agent`,
`merchant_agent`) add their types, prompts, tool contracts, and gates on top; the
runtimes import both. One module per mechanism:

| Module | Holds |
|---|---|
| `config.py` | `BaseAgentConfig`: identity, models, budgets, capabilities, memory, caps, long sessions; `append_only_history`, which selects the turn loop based on the model |
| `fencing.py` | `Fence`: sanitizing and fencing text the model reads as data; chip hygiene |
| `memory.py` | `MemoryStore` contract, write filter, `validate_fact`, extraction, `MemoryRuntime` |
| `skills.py` | `SkillRegistry`: loads `SKILL.md` directories and renders the prompt index |
| `prompt_assembly.py` | Where the cache breakpoints go (static system block, tool array, newest persisted message); where the per-request context goes (a system message after the user's message each turn, or a second system block on earlier models); that context's clock |
| `grounding.py` | `GroundingRule` and the matchers; `first_forced_tool`; used on earlier models only |
| `presentation.py` | `PresentationComponent`, `PresentationExtension`, `run_presentation`; `enrich_partial` for `ui_partial` frames |
| `delegation.py` | `DelegateExtension`: an isolated model task behind a tool |
| `execution.py` | `BaseToolExecutor`: dispatch, failure ladder, skills, presentation, delegates, memory; `split_status` (a call's `status` line, handed to the host) |
| `streaming.py` | `AgentEvent` (the event list is in the module docstring), `ToolOutcome`, `to_sse` |
| `turn.py` | Messages API turn helpers: user text; history compaction (earlier models); eager tool dispatch; `StreamedRound` (a round's `ui_partial` frames as it streams, and an error result for unparsed input); `round_closes_turn` (on earlier models, a round made up of rendered components and the chips ends the turn); tool-result blocks; usage; the model-call log record; the stop reasons that end a turn and their notice; the transcript slice |
| `agent_sdk.py` | The SDK runtimes' shared plumbing and its `round_closes_turn` hook (needs `claude-agent-sdk`) |
| `mcp_server.py` | The MCP servers' shared plumbing: `registrar` (leaves out switched-off tools and the `status` argument) and the loopback bind guard (needs `mcp`) |
| `manifest.py` | Resolves a Managed Agents manifest; run by `scripts/deploy_managed_agent.sh` |
| `testing.py` | Scripted stand-ins for the streaming and `create` client calls, plus a spy memory store, for credential-free tests |
| `types.py` | `MemoryFact`, `MemoryCategory`, `ClockContext` |
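
The placement rules listed for `prompt_assembly.py` can be sketched as below. This is a
minimal illustration, not the module's code: `assemble_request` and its parameters are
hypothetical, and `persisted` is the conversation so far, ending with the user's message.
The per-turn context goes in a system-role message after it.

```python
from copy import deepcopy


def assemble_request(static_system, tools, persisted, context, *, earlier_model):
    """Hypothetical helper: place three cache breakpoints and the per-request context."""
    mark = {"type": "ephemeral"}

    # Breakpoint 1: the static system block.
    system = [{"type": "text", "text": static_system, "cache_control": dict(mark)}]

    # Breakpoint 2: the last tool, which closes the tool array.
    tools = deepcopy(tools)
    if tools:
        tools[-1]["cache_control"] = dict(mark)

    # Breakpoint 3: the last content block of the newest persisted message.
    # Work on a copy so the mark goes on the outgoing request only.
    messages = deepcopy(persisted)
    if messages:
        newest = messages[-1]
        if isinstance(newest["content"], str):
            newest["content"] = [{"type": "text", "text": newest["content"]}]
        newest["content"][-1]["cache_control"] = dict(mark)

    if earlier_model:
        # Second system block, placed after the cached static one.
        system.append({"type": "text", "text": context})
    else:
        # A system message after the user's message, where it stays in the history.
        persisted.append({"role": "system", "content": context})
        messages.append({"role": "system", "content": context})

    return {"system": system, "tools": tools, "messages": messages}
```

Because caching matches on a prefix, context placed after the newest message can change
every turn without touching anything before it, while a changing second system block
sits ahead of the whole message history.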
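
For orientation, a Server-Sent Events encoder in the spirit of `to_sse` from
`streaming.py` might look like this sketch. `encode_sse` and its signature are
hypothetical; the real event list is in the module docstring.

```python
import json


def encode_sse(event_type, payload):
    """Hypothetical encoder: one SSE frame with a named event and a JSON body."""
    # json.dumps escapes newlines inside strings, so the body fits one `data:` line.
    body = json.dumps(payload)
    # The blank line at the end tells the client to dispatch the event.
    return f"event: {event_type}\ndata: {body}\n\n"


# Placeholder event name and payload, for illustration only.
frame = encode_sse("example", {"title": "Cart"})
```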
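
A loopback bind guard like `enforce_local_only_bind` in `mcp_server.py` could be as small as the sketch
below. `require_loopback` is a hypothetical name. The reference MCP servers bind to loopback
unless an environment variable states that an authenticating gateway is in front of them
(`STOREFRONT_MCP_UNSAFE_ALLOW_NO_AUTH=1` for the storefront server).

```python
import ipaddress
import os


def require_loopback(host, gateway_env):
    """Hypothetical guard: return `host` if it is loopback or `gateway_env` is set to 1, otherwise raise ValueError."""
    # The variable states that an authenticating gateway is in front.
    if os.environ.get(gateway_env) == "1":
        return host
    if host == "localhost":
        return host
    try:
        is_loopback = ipaddress.ip_address(host).is_loopback
    except ValueError:
        # Not an IP literal, so it cannot be verified as loopback.
        is_loopback = False
    if not is_loopback:
        raise ValueError(f"refusing to bind to non-loopback host {host!r}")
    return host
```

With the variable unset, `127.0.0.1` and `::1` pass, while `0.0.0.0` (all interfaces) is refused.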

Extras: `[sdk]` and `[mcp]` install the optional dependencies of `agent_sdk.py` and
`mcp_server.py` respectively; `[examples]` adds what the example hosts import. The test
tools are pinned in `requirements-dev.txt`.
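
To see which of these extras an environment lacks, a quick check along these lines may
help. `missing_extras` is a hypothetical helper, and the mapping from extra to import
name (`claude_agent_sdk`, `mcp`) is an assumption based on the package names above.

```python
from importlib.util import find_spec

# Assumed mapping: extra name -> top-level module its dependency provides.
EXTRA_MODULES = {"sdk": "claude_agent_sdk", "mcp": "mcp"}


def missing_extras(extra_modules=EXTRA_MODULES):
    """Hypothetical helper: list extras whose module cannot be found."""
    # find_spec returns None for a missing top-level module without importing it.
    return [extra for extra, module in extra_modules.items() if find_spec(module) is None]
```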

Tests: `pytest commerce-common/tests`.
